# Running the GPU steps as batch jobs on a cluster

> **Status: written down, not yet run on a customer's cluster.** The design loop this drives has been run many times on single data-centre GPUs, which is the guide's Route A. What is untested is pushing each step through a cluster scheduler from a Claude Code session. Expect to adjust node selection, storage and the image for your site.

This is the [guide](../README.md)'s Route B. Claude Code still holds the loop; the only change from Route A is that each GPU step in [`steps.md`](../steps.md) becomes one batch job that the session writes, submits with `kubectl` or `sbatch`, waits for, and reads back. There is deliberately no wrapper script here: your platform team already has conventions for GPU jobs, and a session that calls `kubectl` and `sbatch` directly, under the rules below, adapts to them faster than a tool of ours would. This page is the cluster-side checklist, one example manifest per object, and those rules. Do Route A once first, so that your `TOOLS.md` is proven before the cluster adds its own unknowns.

## What the cluster side needs

### Kubernetes

- **Where Claude Code runs:** any machine with `kubectl` and a kubeconfig context for the cluster. It needs no GPU itself.
- **One namespace, and an identity scoped to it** that can create, get, list, watch and delete Jobs, Pods and PersistentVolumeClaims, read `pods/log` and use `pods/exec` — nothing cluster-wide, no node access. A Role of roughly this shape, bound to your user or service account, is enough on a default cluster; check it against your cluster's admission policies, since some sites also require quotas, priority classes or pod-security labels on the namespace:

  ```yaml
  kind: Role
  apiVersion: rbac.authorization.k8s.io/v1
  metadata: {name: binder-design, namespace: <your-namespace>}
  rules:
    - {apiGroups: ["batch"], resources: ["jobs"], verbs: ["create", "get", "list", "watch", "patch", "delete"]}
    - {apiGroups: [""], resources: ["pods", "persistentvolumeclaims"], verbs: ["create", "get", "list", "watch", "patch", "delete"]}
    - {apiGroups: [""], resources: ["pods/log"], verbs: ["get"]}
    - {apiGroups: [""], resources: ["pods/exec"], verbs: ["create", "get"]}
  ```
- **A container image,** pullable from that namespace, with the tools from the guide's section 4 and their weights baked in, plus `bash` and `tar`. Building it is a task for whoever administers your compute: each tool's own repository is its install guide, the weights go in at build time so that no job downloads anything, and your `TOOLS.md` records what went in and how each tool is called inside it.
- **A work volume** that every job mounts at `/work`: one PersistentVolumeClaim, on a ReadWriteMany storage class if your cluster offers one (then pods may land on any GPU node); otherwise ReadWriteOnce with every pod pinned to one GPU node by a `kubernetes.io/hostname` selector, which is fine for a first run. Tens of gigabytes is enough when the weights are in the image. A small utility pod that mounts the same volume and sleeps gives `kubectl cp` and `kubectl exec` somewhere to land; [`workspace.example.yaml`](workspace.example.yaml) is the shape of both.
- **The GPU resource name** your device plugin advertises (`nvidia.com/gpu` unless your platform team says otherwise) and **the node labels and taints** your GPU pool carries, which become the Job's `nodeSelector` and `tolerations`; these vary by cloud and by site. If your own account may read nodes, `kubectl --context <ctx> get nodes --show-labels` shows the labels and `describe node <node>` shows the taints; run these yourself during setup, since both are cluster-scoped and the session's rules forbid that. Otherwise ask.
- **A GPU quota you know.** Jobs beyond it sit `Pending`, and a Job's deadline counts that waiting time.
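
The Role grants nothing until it is bound, so it is worth checking the result before the first job. A minimal sketch, assuming the Role keeps the name `binder-design` and is bound to a user; the context, namespace and user values and the helper names (`k`, `render_binding`, `check_access`) are hypothetical.

```bash
# Hypothetical values: replace with your own context, namespace and identity.
CTX=my-context
NS=my-namespace
SUBJECT=someone@example.com

# Hypothetical helper: pin every call to one context and one namespace.
k() { kubectl --context "$CTX" -n "$NS" "$@"; }

# Print a RoleBinding that attaches the Role to one user.
render_binding() {
  cat <<EOF
kind: RoleBinding
apiVersion: rbac.authorization.k8s.io/v1
metadata: {name: binder-design, namespace: $NS}
subjects:
  - {kind: User, name: "$SUBJECT", apiGroup: rbac.authorization.k8s.io}
roleRef: {kind: Role, name: binder-design, apiGroup: rbac.authorization.k8s.io}
EOF
}

# Ask the API server about each permission; return 1 if any is missing.
check_access() {
  missing=0
  for check in "create jobs.batch" "delete jobs.batch" "create pods" \
      "create persistentvolumeclaims" \
      "get pods --subresource=log" "create pods --subresource=exec"; do
    # $check is unquoted on purpose so it splits into verb, resource and flag.
    if k auth can-i $check --quiet; then
      echo "ok: $check"
    else
      echo "missing: $check"
      missing=1
    fi
  done
  return "$missing"
}
```

Hand the output of `render_binding` to whoever administers the namespace, then run `check_access` under the bound identity.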

Write the context, namespace, image, GPU resource name, node selector and tolerations, storage class and a short run id into the "Where the GPU work runs" section of your `TOOLS.md` (the guide's [`TOOLS.md.example`](../TOOLS.md.example) has the lines). [`gpu-job.example.yaml`](gpu-job.example.yaml) is the shape of one step: the session copies it per step, fills in the name, command and resources, applies it, waits for it, saves `kubectl logs` under `jobs/` in your working folder, and reads the result. It can wait with `kubectl wait` or by polling `kubectl get job`; note that `kubectl wait --for=condition=complete` keeps waiting until its timeout when the Job fails, whereas polling can stop on either outcome. Small inputs go onto the volume and small outputs come back with `kubectl cp` against the utility pod; short CPU commands (listing a folder, running a scoring script over confidence files) run there with `kubectl exec`.
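
One step's round trip can be sketched as the commands below. This illustrates what the session types rather than a wrapper to install; it assumes a manifest already filled in from `gpu-job.example.yaml`, a Job that tees its output to `/work/logs/<job-name>.log`, and hypothetical values and helper names throughout.

```bash
# Hypothetical values: take the real ones from TOOLS.md.
CTX=my-context
NS=my-namespace
UTIL_POD=r01-workspace-pod

k() { kubectl --context "$CTX" -n "$NS" "$@"; }

# Copy a small file onto the volume, or back off it, through the utility pod.
push() { k cp "$1" "$UTIL_POD:/work/$2"; }
pull() { k cp "$UTIL_POD:/work/$1" "$2"; }

# Poll until the Job is Complete (0) or Failed (1); 2 means kubectl failed.
# activeDeadlineSeconds on the Job is what bounds this loop.
wait_job() {
  while :; do
    state=$(k get job "$1" \
      -o jsonpath='{.status.conditions[?(@.status=="True")].type}') || return 2
    case " $state " in
      *" Complete "*) return 0 ;;
      *" Failed "*) return 1 ;;
    esac
    sleep 20
  done
}

# Apply one manifest, wait for it, and save its log under jobs/.
run_step() {
  name=$1
  manifest=$2
  mkdir -p jobs
  k apply -f "$manifest" || return 2
  rc=0
  wait_job "$name" || rc=$?
  # After a deadline kill the pod may be gone; fall back to the copy on the
  # volume (assumed path: /work/logs/<job-name>.log).
  k logs "job/$name" > "jobs/$name.log" 2>/dev/null ||
    k exec "$UTIL_POD" -- cat "/work/logs/$name.log" > "jobs/$name.log"
  return "$rc"
}
```

For example, with hypothetical names: `push target.pdb inputs/target.pdb`, then `run_step r01-fold-a jobs/r01-fold-a.yaml`. `kubectl cp` runs `tar` inside the pod, which is why the image needs it.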

### Slurm

Run Claude Code on a login node, from a working folder on the filesystem the compute nodes share, with the tools installed in an environment or container the compute nodes can activate. Each GPU step is a short batch script the session writes under `jobs/` and submits with `sbatch --wait`, so the command returns when the step ends. The script names the partition, `--gres=gpu:<n>`, `--cpus-per-task`, `--mem`, `--time` and whatever account or QoS options your site requires, activates the environment as its first command after the `#SBATCH` lines (`sbatch` stops reading directives at the first command), and writes its log beside itself. `squeue -u $USER` and `sacct -j <id> --format=State,Elapsed,MaxRSS` give status and the reason for a failure; inputs and outputs are already on the shared filesystem, so nothing is copied. Put the partition, the extra `sbatch` options and the activation line in `TOOLS.md`. Check the `--gres` spelling and the time format your site expects.
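
A minimal sketch of one such step, assuming submission from the working folder; the partition, activation line, resource sizes and the helper names `write_step` and `submit_step` are hypothetical, and your site may need account or QoS lines as well.

```bash
# Hypothetical values: take the real ones from TOOLS.md.
PARTITION=gpu
ACTIVATE='source /shared/envs/binder/bin/activate'

# Write jobs/<name>.sbatch. Arguments: name, time limit, command line.
write_step() {
  mkdir -p jobs
  # The GPU, CPU and memory sizes below are placeholders, not recommendations.
  cat > "jobs/$1.sbatch" <<EOF
#!/bin/bash
#SBATCH --job-name=$1
#SBATCH --partition=$PARTITION
#SBATCH --gres=gpu:1
#SBATCH --cpus-per-task=8
#SBATCH --mem=32G
#SBATCH --time=$2
#SBATCH --output=jobs/%x-%j.log
$ACTIVATE || exit 1
set -euo pipefail
$3
EOF
}

# Submit, block until the job ends, print accounting, return the job's exit code.
submit_step() {
  rc=0
  id=$(sbatch --wait --parsable "jobs/$1.sbatch") || rc=$?
  id=${id%%;*}  # --parsable may append ";<cluster>" to the job id
  if [ -n "$id" ]; then
    sacct -j "$id" --format=JobID,State,ExitCode,Elapsed,MaxRSS
  fi
  return "$rc"
}
```

`%x` and `%j` in `--output` expand to the job name and job id. `set -euo pipefail` comes after the activation line because activation scripts often read unset variables.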

## Rules the session follows on a cluster

Paste these rules into your first message.

1. **Stay in the box.** Every `kubectl` command carries `--context <ctx> -n <namespace>` explicitly, never whatever the current context happens to be; every `sbatch` names the partition. No cluster-scoped command, ever.
2. **Name, label, and remove narrowly.** Every object is named `<run-id>-<step>-<suffix>` and labelled `app=binder-design,run=<run-id>`. Objects are removed by exact name, after listing what carries both of this run's labels; never by one broad label on its own, never across namespaces. In a shared namespace a broad selector removes other people's work.
3. **Bounded jobs only.** Every Job has `backoffLimit: 0`, an `activeDeadlineSeconds`, CPU, memory and GPU limits, `automountServiceAccountToken: false`, no secrets mounted and no network use; its command tees its own output to `/work/logs/` so the log survives a deadline kill. Slurm scripts carry `--time` and write their log to the shared folder.
4. **One job per tool per batch of candidates,** never one per candidate: loading a model costs more than scoring one more complex. Several jobs at once only up to the GPU quota you state; long steps run in the background while the session reads earlier results and keeps the report current.
5. **On failure, change something.** Read the Job's status reason (`DeadlineExceeded`, `OOMKilled`, a non-zero exit) and the log tail, say in one line what went wrong and what will be different, then resubmit. Never the same command into the same failure.
6. **Pull back tables and selected models,** not whole prediction folders; keep `designs.csv` and `report.md` current in the working folder as the guide asks. Finish with nothing running, remove this run's utility pod by name, and leave the volume until you have copied what you need; remove it, by name, only when you say so.
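
Rules 1, 2 and 5 can be sketched as commands, so you can recognise them in the session's output. A minimal sketch, assuming both labels are also set on each Job's pod template and that logs land at `/work/logs/<job-name>.log`; the values and helper names are hypothetical.

```bash
# Hypothetical values: take the real ones from TOOLS.md.
CTX=my-context
NS=my-namespace
RUN=r01
UTIL_POD=r01-workspace-pod

# Rule 1: context and namespace on every call.
k() { kubectl --context "$CTX" -n "$NS" "$@"; }

# Rule 2: list what carries both of this run's labels, as type/name lines.
list_run() { k get jobs,pods,pvc -l "app=binder-design,run=$RUN" -o name; }

# Rule 2: delete one object by exact type/name, only if that listing has it.
remove_exact() {
  if list_run | grep -Fxq -- "$1"; then
    k delete "$1"
  else
    echo "refusing: $1 does not carry this run's labels" >&2
    return 1
  fi
}

# Rule 5: Job reason, then container reason and exit code, then the log tail.
why_failed() {
  k get job "$1" \
    -o jsonpath='{.status.conditions[?(@.type=="Failed")].reason}{"\n"}'
  # job-name is a label the Job controller sets on the pods it creates.
  k get pods -l "job-name=$1" -o jsonpath='{range .items[*]}{.status.containerStatuses[*].state.terminated.reason}{" exit="}{.status.containerStatuses[*].state.terminated.exitCode}{"\n"}{end}'
  # Assumed log path on the work volume.
  k exec "$UTIL_POD" -- tail -n 40 "/work/logs/$1.log"
}
```

`remove_exact` takes a name as `-o name` prints it, for example `job.batch/r01-fold-a` (hypothetical), so a typo or another run's object is refused rather than deleted.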

## Security and data handling

- **Least privilege.** A namespace-scoped identity; no node access; no service-account token in any pod; no secrets mounted, because no step needs one.
- **No network from jobs.** With weights in the image and inputs on the volume, no step makes an outbound call. Where your network plugin enforces NetworkPolicy, a default-deny egress policy on the namespace turns that from a property of the tools into a guarantee, provided no other policy in the namespace allows egress for the same pods (policies are additive).
- **What is on the volume** (target files, every candidate sequence and model, the scores) is, on your own targets, the confidential material the guide's section 10 describes. Put the namespace and its storage where such material may live, and remove the volume when the campaign is archived.
- **What goes to the model** is only what the session reads: job status, log tails, and the tables and files it opens. The bulk stays on the volume or the shared filesystem.
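
A minimal sketch of the deny-egress policy, assuming the pods themselves carry `app=binder-design`; the namespace value, the policy name and the helper name are hypothetical. It selects by label so that other workloads in a shared namespace are untouched; use `podSelector: {}` instead to cover a namespace that is yours alone.

```bash
# Hypothetical value: replace with your namespace.
NS=my-namespace

# Print a policy that lists Egress with no egress rules, so it allows no
# outbound traffic (DNS included) for the selected pods.
render_deny_egress() {
  cat <<EOF
kind: NetworkPolicy
apiVersion: networking.k8s.io/v1
metadata: {name: binder-design-deny-egress, namespace: $NS}
spec:
  podSelector:
    matchLabels: {app: binder-design}
  policyTypes: ["Egress"]
EOF
}

render_deny_egress
```

The session's Role does not cover NetworkPolicy objects, so an administrator applies this once. Image pulls are made by the node rather than the pod, so the policy does not block them.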

## Troubleshooting

| Symptom | Likely cause | What to do |
|---------|-------------|-----------|
| A Job's pod sits `Pending` or is never created, then the Job ends `DeadlineExceeded` | No free GPU of the kind you selected, a node selector or toleration that matches no node, or the namespace quota is used up | While it is `Pending`: `kubectl --context <ctx> -n <ns> describe pod <pod-name>`; if there is no pod, `describe job <job-name>`. The Events section names the reason. Fix the selector or tolerations in `TOOLS.md`, wait for quota, or ask for fewer GPUs at once. |
| `OOMKilled` | The container hit its memory limit (host memory, not GPU memory) | Raise the memory limit; alignment-based and diffusion-based predictors need more. GPU out-of-memory shows in the log instead: smaller batches, or one predictor per job. |
| `ErrImagePull` / `ImagePullBackOff` | Wrong image name, or the namespace cannot read your registry | Check the image line in `TOOLS.md`; add `imagePullSecrets` to both manifests. |
| The utility pod is `Pending` with a volume event | The storage class does not support the access mode asked for, or a ReadWriteOnce volume is attached to another node | See "A work volume" above; `describe pvc` and `describe pod` say which. |
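| Permission denied writing under `/work` | The image runs as a non-root user and the fresh volume is root-owned | Set the pod-level `securityContext.fsGroup` to the image user's group id in both manifests. Some storage drivers ignore `fsGroup`; if yours does, ask your platform team to set the ownership. |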
| A tool cannot find its weights, or tries to download them | The weights path inside the image differs from what `TOOLS.md` says, or the tool defaults to fetching | Fix `TOOLS.md`; point the tool's weights or cache variable at the baked-in path. |
| Slurm job ends `TIMEOUT` or `OUT_OF_MEMORY` in `sacct` | `--time` or `--mem` too small for the batch | Time one small batch first and size from that; split the batch. |
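
Sizing a time limit from one small batch is a single proportion. A minimal sketch, assuming run time grows roughly linearly with the number of candidates; the 1.5× margin, the example numbers and the helper names are hypothetical. The small batch's elapsed seconds can come from `sacct -j <id> --format=ElapsedRaw`.

```bash
# Arguments: seconds the small batch took, its size, size of the full batch.
# Prints ceil(elapsed * full / small * 1.5); 1.5 is an assumed safety margin.
size_seconds() {
  echo $(( ($1 * $3 * 3 + $2 * 2 - 1) / ($2 * 2) ))
}

# Format seconds as hours:minutes:seconds for --time.
to_hms() {
  printf '%02d:%02d:%02d\n' $(( $1 / 3600 )) $(( $1 % 3600 / 60 )) $(( $1 % 60 ))
}

# Made-up example: 10 candidates took 600 s, the full batch has 200.
to_hms "$(size_seconds 600 10 200)"  # prints 05:00:00
```

The estimate leans high, because the one-off model load in the small batch is scaled up with the rest. On Kubernetes the same number of seconds is a starting point for `activeDeadlineSeconds`, plus the time you expect the Job to wait for a GPU.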
